# Connectors, skills, and plugins
Source: https://claude.com/docs/extend/overview

Choose how to customize Claude: MCP connectors give it access to your tools, skills teach it how you do a task, and plugins package both as one install.

You can customize Claude with [MCP connectors](/docs/connectors/getting-started), [skills](/docs/skills/overview), and [plugins](/docs/plugins/overview). MCP connectors give Claude access to a tool or data source, and skills teach it how to do a task the way you or your team does it. Plugins package skills, MCP connectors, commands, and agents into one unit that you can install once and share with others.

You add all three in claude.ai or the Claude desktop app. Open [**Customize**](https://claude.ai/customize) in the sidebar, or **Plugins** if your sidebar shows that label instead. [Plugin feature support across platforms](/docs/plugins/platform-support) lists which parts of a plugin work in chat, Cowork, and Claude Code.

> [!NOTE]
>
> To make a connector or plugin for other people to install, see [Build for Claude](/docs/build/overview). Anyone on a paid Claude plan can submit one to Anthropic's directory for review without first applying to a partner program. On Team and Enterprise plans, an Owner submits it.

## Choose plugins, connectors, or skills

Each of the first three cards below leads to the setup page for plugins, connectors, or skills. The last card is for Owners who manage plugins for a Team or Enterprise organization.

> [card] [Plugins](/docs/plugins/overview)
>
> Add a set of connectors, skills, and commands with one install, such as everything for one tool or your team's standard setup.

> [card] [MCP connectors](/docs/connectors/getting-started)
>
> Give Claude access to a tool or data source, such as your files, calendar, issue tracker, or an internal API.

> [card] [Skills](/docs/skills/how-to)
>
> Have Claude do a task a particular way, such as your release-note format, your contract checklist, or your weekly report.

> [card] [Plugins for your organization](/docs/plugins/admin)
>
> If you're an Owner on a Team or Enterprise plan, choose which plugins members can add, install some for everyone, and add your organization's own.

## Compare connectors, skills, and plugins

* **[MCP connectors](/docs/connectors/getting-started)** connect Claude to an external service, such as your files, calendar, issue tracker, or an internal API, so Claude can read from it and act in it. Each connector is a connection to an MCP server that the service runs so Claude can reach it. [Your connectors](https://claude.ai/customize/connectors/yours) lists the ones you've added.
* **[Skills](/docs/skills/overview)** are written instructions, optionally with scripts and reference files, that Claude loads when the task you give it calls for them. Use a skill when you want Claude to follow your process for a task.
* **[Plugins](/docs/plugins/overview)** are installable packages. One plugin can hold skills, MCP connectors, commands you run by name, and agents that Claude delegates parts of a task to. You can add a skill or a connector on its own, so use a plugin when you want several of them installed and shared as one unit.
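
The comparison above can be sketched as a small data model that shows what each of the three holds and when a plugin is worth using. This is a minimal illustration, not a Claude API: the classes, the `package` function, the example names, and the `example.com` URL are all hypothetical.

```python
from dataclasses import dataclass, field
from typing import Union

# Hypothetical types for illustration only; none of these are part of a Claude API.


@dataclass(frozen=True)
class Connector:
    """A connection to the MCP server that an external service runs."""
    name: str
    server_url: str


@dataclass(frozen=True)
class Skill:
    """Written instructions, optionally with scripts and reference files."""
    name: str
    instructions: str
    files: tuple[str, ...] = ()


@dataclass
class Plugin:
    """One installable package that can hold all four kinds of component."""
    name: str
    skills: list[Skill] = field(default_factory=list)
    connectors: list[Connector] = field(default_factory=list)
    commands: list[str] = field(default_factory=list)
    agents: list[str] = field(default_factory=list)


def package(
    name: str, parts: list[Union[Skill, Connector]]
) -> Union[Skill, Connector, Plugin]:
    """Return a single part as is, or wrap several parts in one plugin."""
    if not parts:
        raise ValueError("nothing to install")
    if len(parts) == 1:
        return parts[0]
    return Plugin(
        name=name,
        skills=[p for p in parts if isinstance(p, Skill)],
        connectors=[p for p in parts if isinstance(p, Connector)],
    )


# Hypothetical example parts.
tracker = Connector("tracker", "https://mcp.example.com/tracker")
notes = Skill("release-notes", "Group changes by feature, then list fixes.")

alone = package("solo", [notes])  # stays a Skill
bundle = package("team-setup", [tracker, notes])  # becomes a Plugin
```

The rule in `package` is a simplification. A plugin that holds a single skill is still a valid plugin, for example when you also want to ship commands or agents with it.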

When a plugin exists for a product you use, it bundles that product's connector with the skills that use it. After you add the plugin, you sign in to its connector from the plugin's page.
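
To make that bundling concrete, the sketch below writes a minimal plugin folder with one connector and one skill that uses it. The file layout (`.claude-plugin/plugin.json`, `.mcp.json`, `skills/<name>/SKILL.md`) and the field names are assumptions based on the Claude Code plugin format, so check them against [Build for Claude](/docs/build/overview). The `scaffold_plugin` function, the `triage-issues` skill, and the server URL are hypothetical.

```python
import json
import tempfile
from pathlib import Path


def scaffold_plugin(root: Path, name: str, server_url: str) -> list[str]:
    """Write a minimal plugin under root and return the relative paths written."""
    # Assumed manifest fields.
    manifest = {"name": name, "description": f"Connector and skills for {name}"}
    # Assumed connector config: only the server address, no credentials.
    connector = {"mcpServers": {name: {"type": "http", "url": server_url}}}
    # Hypothetical skill: frontmatter says when to use it, the body gives the steps.
    skill = "\n".join([
        "---",
        "name: triage-issues",
        "description: Use when asked to triage new issues in the tracker.",
        "---",
        "",
        f"1. List new issues with the {name} connector.",
        "2. Label each issue as a bug, feature, or question.",
    ])

    # Assumed layout, mapped from relative path to file contents.
    files = {
        ".claude-plugin/plugin.json": json.dumps(manifest, indent=2),
        ".mcp.json": json.dumps(connector, indent=2),
        "skills/triage-issues/SKILL.md": skill,
    }
    for relative_path, text in files.items():
        path = root / relative_path
        path.parent.mkdir(parents=True, exist_ok=True)
        path.write_text(text + "\n", encoding="utf-8")
    return sorted(files)


if __name__ == "__main__":
    # Write to a temporary folder that is removed afterward.
    with tempfile.TemporaryDirectory() as tmp:
        for written in scaffold_plugin(
            Path(tmp), "tracker", "https://mcp.example.com/tracker"
        ):
            print(written)
```

The connector entry holds no credentials because each person signs in to the connector after adding the plugin.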

The following diagram shows where each of the three comes into play when you send one request.

![Diagram read left to right. You ask in chat, Cowork, or Claude Code, and the request goes to Claude. A skill, written instructions with your steps, format, or checklist, feeds into Claude, which reads it when your request needs it. Claude calls a connector, a connection to the service's MCP server, which reads and acts in a service you use: your tools and data, such as files, calendar, chat, an issue tracker, internal APIs, and more. A dashed wrapper labeled plugin, optional, encloses the skill and the connector, captioned one package for both.](https://mintcdn.com/claude-ai/-njlLvrWxFCRdJVz/images/extend/how-connectors-skills-plugins-fit.svg?fit=max\&auto=format\&n=-njlLvrWxFCRdJVz\&q=85\&s=372738e15abde6a69704ebf43b5472f0)
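
The same flow can be traced in a toy simulation: a skill shapes the answer only when the request needs it, and the connector fetches data from the service. This is a rough sketch, not how Claude is implemented. A phrase match stands in for Claude's judgment about which skill applies, and an in-process function stands in for the service's MCP server. The message shape assumes MCP's JSON-RPC `tools/call` request, and the `list_issues` tool, the skill, and the issue data are hypothetical.

```python
import json

# Hypothetical data held by the service.
ISSUES = [
    {"title": "Fix login redirect", "state": "closed"},
    {"title": "Add CSV export", "state": "open"},
]

# Hypothetical skill: a trigger phrase and the format it asks for.
SKILL = {"trigger": "weekly report", "heading": "Done this week:", "bullet": "- "}


def tracker_server(raw_request: str) -> str:
    """Stand-in for an MCP server with one tool that filters issues by state."""
    request = json.loads(raw_request)
    state = request["params"]["arguments"]["state"]
    titles = [issue["title"] for issue in ISSUES if issue["state"] == state]
    result = {"content": [{"type": "text", "text": "\n".join(titles)}]}
    return json.dumps({"jsonrpc": "2.0", "id": request["id"], "result": result})


def call_connector(tool: str, arguments: dict) -> str:
    """Send one tools/call message (assumed shape) and return the text result."""
    message = {
        "jsonrpc": "2.0",
        "id": 1,
        "method": "tools/call",
        "params": {"name": tool, "arguments": arguments},
    }
    response = json.loads(tracker_server(json.dumps(message)))
    return response["result"]["content"][0]["text"]


def handle(request: str) -> str:
    """Fetch closed issues, and apply the skill's format if the request matches."""
    needs_skill = SKILL["trigger"] in request.lower()
    titles = call_connector("list_issues", {"state": "closed"}).splitlines()
    if not needs_skill:
        return ", ".join(titles)
    return "\n".join([SKILL["heading"]] + [SKILL["bullet"] + t for t in titles])


print(handle("Which issues closed?"))
print(handle("Write my weekly report"))
```

Both requests read the same data through the connector. Only the second matches the skill, so only the second comes back in the report format.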

## Where your connectors, skills, and plugins are available

Connectors, skills, and plugins you add in claude.ai or the desktop app are saved to your account, so they're available in chat wherever you sign in: web, desktop, or mobile. Claude Code picks them up when you sign in there with the same account. A plugin saved to your account also loads in your Cowork tasks. Plugins you install from the Claude Code command line aren't added to your account.

In chat, you can use a plugin's skills, commands, and connectors. Cowork and Claude Code also run its agents. [Plugin feature support across platforms](/docs/plugins/platform-support) lists each component by app.
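
The rules in this section can be summarized as a lookup from where you installed a plugin and where you're using it to the parts that work. This is a simplified sketch that covers only the four component types named on this page. The `usable_parts` function and the string labels are hypothetical, and it assumes that a plugin installed from the command line works only in Claude Code.

```python
# Component types each app supports, per this page. Labels are hypothetical.
CHAT_PARTS = frozenset({"skills", "commands", "connectors"})
SUPPORTED = {
    "chat": CHAT_PARTS,
    "cowork": CHAT_PARTS | {"agents"},
    "claude-code": CHAT_PARTS | {"agents"},
}


def usable_parts(
    plugin_parts: set[str],
    app: str,
    installed_from: str,
    same_account: bool = True,
) -> set[str]:
    """Return the parts of a plugin that work in the given app."""
    if installed_from == "command-line":
        # Not saved to the account; assumed to load only in Claude Code.
        loads = app == "claude-code"
    elif installed_from == "account":
        # Added in claude.ai or the desktop app; follows the signed-in account.
        loads = same_account
    else:
        raise ValueError(f"unknown install source: {installed_from}")
    return plugin_parts & SUPPORTED[app] if loads else set()


parts = {"skills", "connectors", "agents"}
print(sorted(usable_parts(parts, "chat", "account")))  # ['connectors', 'skills']
print(sorted(usable_parts(parts, "chat", "command-line")))  # []
```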

## Next steps

* [Add your first connector](/docs/connectors/getting-started): connect one from the directory and use it in a conversation
* [Skills overview](/docs/skills/overview): turn on a skill Anthropic provides or add one of your own
* [Plugins](/docs/plugins/overview): find a plugin and add it to your account
* [Plugin feature support across platforms](/docs/plugins/platform-support): check whether a plugin's parts work where you use Claude
* [Build for Claude](/docs/build/overview): build a plugin or MCP server for other people and list it in Anthropic's directory